# HIPAA settings example

Example `managed-settings.json` and `managed-mcp.json` files for an organization that has the HIPAA configuration applied and wants to limit how session content can leave a developer's computer.
Once deployed, the files take effect whether or not the HIPAA configuration is applied.

> [!WARNING]
> These files are a sample that we recommend as a starting point.
> Your organization is responsible for deciding what its own environment needs and for confirming that its configuration meets those needs.

The files require Claude Code v2.1.285 or later, and Claude Desktop v2.19675.0 or later for the Code tab and Cowork.

Start with [Set up Claude Code (local mode) for a HIPAA-ready organization](https://code.claude.com/docs/en/hipaa-setup), which covers versions, network access, and a four-key starting sample.
For the Claude Desktop policy and Cowork, see [Set up Cowork (local mode) for a HIPAA-ready organization](https://claude.com/docs/cowork/hipaa-setup).

## Files

| File | Purpose |
|---|---|
| [`settings-hipaa.json`](./settings-hipaa.json) | Deploy as `managed-settings.json`. Sandboxed commands reach only the hosts you list, and the retention period for local session data is 30 days. [Tighten further](#tighten-further) lists optional changes. |
| [`managed-mcp-hipaa.json`](./managed-mcp-hipaa.json) | Deploy as `managed-mcp.json` beside the settings file to [turn MCP off](https://code.claude.com/docs/en/managed-mcp#disable-mcp-entirely). Keep the `mcpServers` key. |

The settings file also governs local sessions in the Code tab of Claude Desktop and, [by default](https://code.claude.com/docs/en/managed-settings#where-and-when-a-policy-applies), Cowork.
[Check which Claude Code managed settings apply in Cowork](https://claude.com/docs/cowork/hipaa-setup#check-which-claude-code-managed-settings-apply-in-cowork) lists what the file's keys change in Cowork.
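
If you edit the MCP file, a quick check can confirm that the `mcpServers` key survived.
This is a minimal sketch, assuming that an empty `mcpServers` object is the form that turns MCP off; `mcp_is_turned_off` is a hypothetical helper.

```python
import json


def mcp_is_turned_off(text: str) -> bool:
    """Hypothetical helper: True if mcpServers is present and lists no server."""
    config = json.loads(text)
    # Assumption: an empty mcpServers object is the form that turns MCP off.
    return config.get("mcpServers") == {}


print(mcp_is_turned_off('{"mcpServers": {}}'))  # True
# A file reduced to {} has lost the key, so the check rejects it.
print(mcp_is_turned_off("{}"))  # False
```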

## Edit before you deploy

On Windows, decide where each copy goes before you edit.
The sandbox can't run on native Windows or WSL1, so `sandbox.failIfUnavailable` makes Claude Code exit at startup there.
Run terminal sessions in WSL2, and deploy the full file inside the WSL2 distribution.
For the Code tab and Cowork, deploy a copy without the `sandbox` block to `C:\Program Files\ClaudeCode\managed-settings.json`.
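
Generating the Windows copy from the full file keeps the two from drifting apart.
This is a minimal sketch; `without_sandbox` is a hypothetical helper, and the input is a two-key stand-in for the real file.

```python
import json


def without_sandbox(text: str) -> str:
    """Hypothetical helper: return the settings JSON minus the sandbox block."""
    settings = json.loads(text)
    settings.pop("sandbox", None)  # every other key is kept unchanged
    return json.dumps(settings, indent=2)


# Stand-in for the contents of the full settings file.
full = '{"cleanupPeriodDays": 30, "sandbox": {"failIfUnavailable": true}}'
print(without_sandbox(full))
```

The copy drops everything under `sandbox`, including `sandbox.network.allowedDomains` and `sandbox.credentials`.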

1. Replace the `forceLoginOrgUUID` placeholder with your [organization ID](https://code.claude.com/docs/en/hipaa-setup#what-each-key-does).
   Until the value matches your organization, Claude Code exits at startup for every claude.ai sign-in.
2. Replace `proxy.example.internal:8080` in the four proxy variables with your proxy's host and port.
   If you have no proxy, delete those four lines and the `NO_PROXY` and `no_proxy` lines.
   An unedited placeholder stops Claude Code from starting.
3. Point `OTEL_EXPORTER_OTLP_ENDPOINT` at your own collector, and put the collector's host in `NO_PROXY` and `no_proxy` beside `localhost` and `127.0.0.1`.
   The collector entry sends exports straight to the collector, because a corporate proxy often can't reach an internal host.
   The loopback entries keep local HTTP MCP servers and other loopback endpoints off the proxy.
   If your proxy is the only route to the collector, leave only the two loopback entries.
4. Replace the placeholder hosts in `sandbox.network.allowedDomains` with your Git host and package registry.
   If either host is internal, add it to `NO_PROXY` and `no_proxy` as in step 3, or the sandbox forwards those requests to your corporate proxy.
5. Set `cleanupPeriodDays` to your retention period.
6. Add the MCP servers, plugin marketplaces, and HTTP hook URLs you have reviewed to `allowedMcpServers`, `strictKnownMarketplaces`, and `allowedHttpHookUrls`.
   As shipped, all three are empty.
   Empty `allowedMcpServers` and `strictKnownMarketplaces` lists block everything, but `allowedHttpHookUrls` is one of the [lists that merge across scopes](#what-these-files-dont-cover), so developers can still add entries to it.
7. Extend the `Read` and `Edit` rules in `permissions.deny`, and the entries in `sandbox.filesystem.denyWrite` and `sandbox.credentials`, to cover the other shells, `PATH` directories, and secrets on your computers.
   Add an `Edit` rule for each credential path you add: `denyWrite` binds sandboxed commands, not Claude's own file edits.
   Yarn and Bun configuration files (`~/.yarnrc`, `~/.yarnrc.yml`, `~/.bunfig.toml`) aren't hidden as shipped, because those tools can't start when the files are hidden.
   Keep registry tokens in the hidden variables instead, and check that no token sits in those files on your computers.
   On Linux and WSL2, a `denyWrite` entry with a wildcard is skipped, so spell paths out there; see [Sandbox path prefixes](https://code.claude.com/docs/en/settings-reference#sandbox-path-prefixes).
   The deny entries match exact names, so cover the spellings your developers use: a relocated `XDG_CONFIG_HOME`, npm's `npm_config_` variables, and pointer variables such as `NPM_CONFIG_USERCONFIG` or `NETRC` aren't covered as shipped.
8. On Linux and WSL2, [install bubblewrap and socat](https://code.claude.com/docs/en/sandboxing#set-up-linux-and-wsl2).
9. In containers that lack the privileges the sandbox needs, such as dev containers, deploy a copy with [`sandbox.enableWeakerNestedSandbox`](https://code.claude.com/docs/en/settings-reference#sandbox-enableweakernestedsandbox) set to `true`, after you read what the weaker mode gives up.
   While that key is `false`, every sandboxed command there fails with a `bwrap` error about [mounting `/proc`](https://code.claude.com/docs/en/sandboxing#bubblewrap-fails-to-start-inside-a-container), and `allowUnsandboxedCommands: false` leaves no fallback.
   Claude Code usually still starts in those containers, so test a sandboxed command rather than the startup.
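
Steps 1 to 5 and step 9 can be scripted so that every copy gets the same values.
This is a minimal sketch, assuming `forceLoginOrgUUID` and all `env` values are strings and that `NO_PROXY` is comma-separated.
It finds the proxy variables by their placeholder value rather than by name.
`fill_in`, the trimmed template, and every host and ID in it are hypothetical.

```python
import copy

PROXY_PLACEHOLDER = "proxy.example.internal:8080"
LOOPBACK = ["localhost", "127.0.0.1"]


def fill_in(settings, org_id, proxy, collector_url, direct_hosts,
            allowed_domains, retention_days, unprivileged_container=False):
    """Hypothetical helper: return an edited copy; proxy=None means no proxy."""
    out = copy.deepcopy(settings)
    env = out["env"]  # assumption: every env value is a string
    out["forceLoginOrgUUID"] = org_id  # step 1

    # Step 2: replace the placeholder, or drop the variables if there is no proxy.
    for key in [k for k, v in env.items() if PROXY_PLACEHOLDER in v]:
        if proxy:
            env[key] = env[key].replace(PROXY_PLACEHOLDER, proxy)
        else:
            del env[key]

    # Steps 2 to 4: direct_hosts are the internal hosts that bypass the proxy.
    for key in ("NO_PROXY", "no_proxy"):
        if proxy:
            env[key] = ",".join(LOOPBACK + direct_hosts)
        else:
            env.pop(key, None)

    env["OTEL_EXPORTER_OTLP_ENDPOINT"] = collector_url  # step 3
    out["sandbox"]["network"]["allowedDomains"] = allowed_domains  # step 4
    out["cleanupPeriodDays"] = retention_days  # step 5
    if unprivileged_container:  # step 9
        out["sandbox"]["enableWeakerNestedSandbox"] = True
    return out


# Hypothetical trimmed template; in practice, load settings-hipaa.json.
template = {
    "env": {"HTTPS_PROXY": "http://proxy.example.internal:8080",
            "NO_PROXY": "localhost,127.0.0.1", "no_proxy": "localhost,127.0.0.1"},
    "sandbox": {"network": {"allowedDomains": []}},
}
result = fill_in(template, "your-org-id", "proxy.corp.test:3128",
                 "https://otel.corp.test:4318", ["otel.corp.test"],
                 ["git.corp.test"], 30)
print(result["env"]["NO_PROXY"])  # localhost,127.0.0.1,otel.corp.test
```

Pass an empty `direct_hosts` list when the proxy is the only route to the collector and your other hosts are external.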

## Tighten further

The file favors a working developer setup over the tightest possible one.
These optional changes tighten it:

- Set `cleanupPeriodDays` lower, for example `7`.
- Empty `sandbox.network.allowedDomains` so sandboxed commands reach no host at all.
  `git` against your Git host and package installs then fail inside the sandbox.
- Add the home-directory files that later run or configure tools outside the sandbox, such as `~/.bashrc`, `~/.profile`, `~/.zshrc`, `~/.gitconfig`, `~/.config/autostart`, `~/Library/LaunchAgents`, and the package-manager files `~/.yarnrc`, `~/.yarnrc.yml` and `~/.bunfig.toml`, to `sandbox.filesystem.denyWrite`, with a matching `Edit` rule for each in `permissions.deny`.
  On Linux and WSL2, create each listed path before you deploy, because the sandbox puts [an unreadable placeholder](https://code.claude.com/docs/en/sandboxing#troubleshooting) in place of a listed path that doesn't exist: an absent `~/.yarnrc.yml` on that list stops every `yarn` command.
  Give the shell files real content, because an empty `~/.bash_profile` or `~/.xinitrc` can break a login.
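
The last change pairs two lists, which is easy to get out of step by hand.
This is a minimal sketch, assuming the rule forms `Edit(~/file)` and `Edit(~/folder/**)`; confirm them against the settings reference.
`protect` and `missing_paths` are hypothetical helpers.

```python
from pathlib import Path


def protect(settings, files, folders):
    """Hypothetical helper: add each path to denyWrite with a matching Edit rule."""
    filesystem = settings.setdefault("sandbox", {}).setdefault("filesystem", {})
    deny_write = filesystem.setdefault("denyWrite", [])
    deny_rules = settings.setdefault("permissions", {}).setdefault("deny", [])
    # Assumption: Edit(path) matches a file, Edit(path/**) a folder's contents.
    pairs = [(p, f"Edit({p})") for p in files]
    pairs += [(p, f"Edit({p}/**)") for p in folders]
    for path, rule in pairs:
        # denyWrite gets the bare path: Linux and WSL2 skip wildcard entries.
        if path not in deny_write:
            deny_write.append(path)
        if rule not in deny_rules:
            deny_rules.append(rule)
    return settings


def missing_paths(entries, home):
    """Hypothetical helper: list the ~/ entries that don't exist under home."""
    return [e for e in entries if not Path(e.replace("~", str(home), 1)).exists()]


settings = protect({}, ["~/.bashrc", "~/.gitconfig"], ["~/.config/autostart"])
print(settings["permissions"]["deny"])
print(missing_paths(settings["sandbox"]["filesystem"]["denyWrite"], Path.home()))
```

Run `missing_paths` on each Linux or WSL2 computer to see which paths to create first.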

## What the keys do

The [settings reference](https://code.claude.com/docs/en/settings-reference) describes each key in full.

| Keys | What they do |
|---|---|
| `forceLoginMethod`, `forceLoginOrgUUID`, `allowedProviders`, `cleanupPeriodDays` | The four keys from the setup page. Claude Code (local mode) refuses cloud providers, LLM gateways, custom base URLs, and sign-ins to other organizations. See [What each key does](https://code.claude.com/docs/en/hipaa-setup#what-each-key-does). |
| `forceRemoteSettingsRefresh` | Claude Code (local mode) exits at startup if it can't fetch fresh server-managed settings. The check runs at startup only, and only in sessions that fetch server-managed settings. |
| `allowManagedHooksOnly`, `allowedHttpHookUrls`, `allowManagedMcpServersOnly`, `allowedMcpServers`, `deniedMcpServers`, `allowManagedPermissionRulesOnly`, `strictKnownMarketplaces`, `strictPluginOnlyCustomization`, `disableSideloadFlags` | Hooks, MCP servers, permission rules, plugins, skills, and agents come from managed settings. Bundled skills, built-in agents, and hooks from plugins that managed settings force-enable still load, and CLAUDE.md files and output styles aren't locked. `deniedMcpServers` names the built-in browser, computer use, and IDE servers, which the allowlist never evaluates. [What developers lose](#what-developers-lose) lists the cost. |
| `permissions` | Blocks these tools, which send content off the computer: WebFetch, Projects (file uploads to a claude.ai project), SendUserFile, ShareOnboardingGuide, and Artifact. Keeps Claude's own file reads and edits out of credential files and folders, and removes bypass permissions mode. |
| `disableRemoteControl`, `enableArtifact`, `syncClaudeAiSkills`, `syncClaudeAiPlugins`, `crossSessionInbound`, `skillOverrides` | Turns off Remote Control, artifact publishing, claude.ai skill and plugin sync, inbound messages from other sessions, and `/auto-mode-setup`. |
| `autoMode` | Keeps the built-in auto mode rules in force. See [Auto mode](#auto-mode). |
| `sandbox` | The Bash commands Claude runs start in the sandbox, and Claude Code (local mode) exits at startup if the sandbox can't start. Commands that match a developer's own `excludedCommands` entries, and commands a developer types at the `!` prompt, run outside it. Only managed settings can list the hosts sandboxed commands reach, and credential files and variables are hidden from those commands. |
| `env` | Sends OpenTelemetry metrics and events to your collector with prompt text, response text, tool details, tool content, and raw API bodies turned off. Routes traffic through your proxy, and turns off error reports, `/feedback`, the feedback survey, and `/install-github-app`. |

In a terminal, managed `env` values overwrite the values set in the shell.
When Claude Desktop or a runner starts the session, [its launch environment takes precedence](https://code.claude.com/docs/en/settings-reference#how-env-values-interact-with-your-shell).
The file doesn't set `CLAUDE_CODE_DISABLE_NONESSENTIAL_TRAFFIC`, because that variable turns off the auto-updater and still leaves WebFetch on.
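
The precedence rule decides which value wins when both sides set the same variable.
This is a simplified model of that rule, not Claude Code's implementation; `effective_env` and both endpoints are hypothetical.

```python
def effective_env(managed, inherited, from_terminal):
    """Simplified model: in each merge, the later dict wins a conflict."""
    if from_terminal:
        return {**inherited, **managed}  # managed values overwrite the shell
    # Claude Desktop or a runner: the launch environment takes precedence.
    return {**managed, **inherited}


KEY = "OTEL_EXPORTER_OTLP_ENDPOINT"
managed = {KEY: "https://otel.corp.test"}  # hypothetical managed collector
inherited = {KEY: "https://other.test"}    # hypothetical conflicting value

print(effective_env(managed, inherited, True)[KEY])   # https://otel.corp.test
print(effective_env(managed, inherited, False)[KEY])  # https://other.test
```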

## What developers lose

Tell developers about these changes before you deploy.

- **Their own skills, commands, and agents**: `strictPluginOnlyCustomization` stops them from loading.
- **Their own permission rules**: `allowManagedPermissionRulesOnly` hides the always-allow choices in permission prompts and ignores the allow, ask, and deny rules in developers' settings files.
  In a Cowork (local mode) task that asks before edits, Claude can't write to connected folders until you [add allow rules for those folders](https://code.claude.com/docs/en/managed-settings#keep-cowork-folder-access-when-only-managed-rules-apply).
- **IDE features in terminal sessions**: denying `ide` stops Claude Code (local mode) from connecting to VS Code or a JetBrains IDE, so `/ide`, IDE diff views, selection context, and diagnostics stop working.
- **`/goal`**: the command can't run while `allowManagedHooksOnly` is set.
- **Private package registries inside the sandbox**: the file hides `~/.npmrc` and the npm, Yarn, Corepack, and Bun token variables from sandboxed commands, so an install that needs a registry token fails there.
  Yarn 1.x reads `~/.npmrc` on every run, so it fails whenever that file exists.
  Yarn and Bun configuration files such as `~/.yarnrc.yml` and `~/.bunfig.toml` stay readable, because those tools can't start when the files are hidden; keep registry tokens in the variables, not in those files.
- **Plugins and account skills in Claude Desktop**: with [`disableSideloadFlags`](https://code.claude.com/docs/en/settings-reference#disablesideloadflags) on the computer, Claude Desktop passes none of the plugins it manages to Code tab or Cowork (local mode) sessions.
  Code tab sessions also start without the skills enabled for the developer's claude.ai account.
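
Because the Yarn and Bun files stay readable, it helps to look for tokens written directly into them.
This is a heuristic sketch, assuming credential keys contain `token`, `password`, `_auth`, or `authIdent` and that a `$NAME` or `${NAME}` value refers to a variable.
`suspect_lines` is a hypothetical helper, and an empty result doesn't prove that a file is clean.

```python
import re
from pathlib import Path

VARIABLE = re.compile(r"\$\{[^}]*\}|\$\w+")
# Assumption: these fragments cover the credential key names in use.
LITERAL = re.compile(
    r"""(token|password|_auth|authident)["']?\s*[:=\s]\s*["']?[^\s"'=:,}]""",
    re.IGNORECASE,
)


def suspect_lines(text):
    """Hypothetical helper: line numbers that appear to hold a literal credential."""
    found = []
    for number, line in enumerate(text.splitlines(), start=1):
        if line.lstrip().startswith("#"):
            continue  # skip comment lines
        # Remove variable references so that only literal values remain.
        if LITERAL.search(VARIABLE.sub("", line)):
            found.append(number)
    return found


for name in (".yarnrc", ".yarnrc.yml", ".bunfig.toml"):
    path = Path.home() / name
    if path.is_file():
        print(path, suspect_lines(path.read_text()))
```

The script prints line numbers only, so it doesn't copy a token into a log.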

## Auto mode

With the HIPAA configuration applied, sessions [start in Manual mode](https://code.claude.com/docs/en/permission-modes#hipaa-configuration), and auto mode stays available.
The file pins `"$defaults"` in `environment`, `soft_deny`, and `hard_deny`, so a developer's own list adds to the built-in entries and can't replace them.
In `environment`, the pin keeps the built-in sensitivity entries.
The pin doesn't limit what the data exfiltration rule trusts: a developer's own `environment` entries are still added, and the rule treats the repositories, domains, and buckets listed there as trusted.
A developer's `allow` entry can still override a `soft_deny` entry, so put anything that must always be blocked in `permissions.deny`.
`classifyAllShell` changes nothing until you add managed allow rules.
[Configure auto mode](https://code.claude.com/docs/en/auto-mode-config) explains how the lists combine.
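
A small model shows what the pin changes and what it leaves open.
This is a sketch, not Claude Code's implementation: it assumes that the managed and developer lists are joined and that `"$defaults"` expands to the built-in entries.
`combine` and the entry text are hypothetical.

```python
def combine(builtin, managed, developer):
    """Simplified model of how one autoMode list is assembled."""
    entries = managed + developer  # assumption: the scopes are joined
    if not entries:
        return list(builtin)  # assumption: no list anywhere keeps the built-ins
    result = []
    for entry in entries:
        result.extend(builtin if entry == "$defaults" else [entry])
    return list(dict.fromkeys(result))  # drop duplicates, keep order


builtin, developer = ["built-in entry"], ["developer entry"]  # hypothetical text
print(combine(builtin, ["$defaults"], developer))  # ['built-in entry', 'developer entry']
print(combine(builtin, [], developer))             # ['developer entry']
```

The developer entry appears in both results, which is why the pin doesn't narrow what `environment` trusts.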

In auto mode, a classifier reviews each action in place of a person, so an injected instruction that the classifier allows runs without anyone approving it.
Keep the `sandbox` block if your developers use auto mode, or set `disableAutoMode` to `"disable"` to remove auto mode.
If you set `disableAutoMode`, keep `strictPluginOnlyCustomization` as well: that key stops user and project subagent files, which can declare their own permission mode, from loading.
Sandboxed Bash commands run without a prompt while `sandbox.autoAllowBashIfSandboxed` is at its default of `true`, apart from the exceptions in [Auto-allow mode](https://code.claude.com/docs/en/sandboxing#auto-allow-mode), so for those commands the sandbox is the control.
Set `sandbox.autoAllowBashIfSandboxed` to `false` if your policy requires a person to approve each command.
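
A policy that keeps a person in the loop combines both changes.
This is a minimal sketch, assuming `disableAutoMode` is a top-level key and that `strictPluginOnlyCustomization` holds a non-empty value when it is on; confirm both against the settings reference.
`require_approval` is a hypothetical helper.

```python
def require_approval(settings):
    """Hypothetical helper: remove auto mode and the sandbox auto-allow."""
    # Without this key, subagent files could declare their own permission mode.
    if not settings.get("strictPluginOnlyCustomization"):
        raise ValueError("keep strictPluginOnlyCustomization set")
    sandbox = {**settings.get("sandbox", {}), "autoAllowBashIfSandboxed": False}
    # Assumption: disableAutoMode sits at the top level of the file.
    return {**settings, "disableAutoMode": "disable", "sandbox": sandbox}


# Trimmed stand-in for the real file; the value True is an assumption.
strict = require_approval({
    "strictPluginOnlyCustomization": True,
    "sandbox": {"failIfUnavailable": True},
})
print(strict)
```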

## Check a computer

Run these checks on one managed computer after you deploy, and again after every edit.

1. Follow [Confirm the settings loaded](https://code.claude.com/docs/en/hipaa-setup#confirm-the-settings-loaded).
2. Ask Claude to run `curl https://example.com`.
   The command fails, because that host isn't in `sandbox.network.allowedDomains`.
3. Ask Claude to run `curl -I https://github.example.com`, with your Git host in place of the placeholder.
   The command gets an HTTP response, because that host is in `sandbox.network.allowedDomains`.
   This check confirms network access only.
   `git` against a private repository can still fail to sign in, because the file hides SSH keys, `~/.git-credentials`, `~/.netrc`, the GitHub token variables, and the `gh` configuration from sandboxed commands.
4. Confirm that your collector receives Claude Code events, and that the `prompt` attribute of `user_prompt` events reads `<REDACTED>`.
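
The last check can run against events exported from your collector.
This is a minimal sketch: the `name` and `attributes` fields are an assumed shape that you adapt to your collector's format, and `prompts_are_redacted` is a hypothetical helper.

```python
def prompts_are_redacted(events):
    """Hypothetical helper: True only if user_prompt events exist and are redacted."""
    # Assumption: each event is {"name": str, "attributes": dict}; endswith
    # tolerates a prefix on the event name.
    prompts = [e for e in events if e["name"].endswith("user_prompt")]
    if not prompts:
        return False  # no events means the check proved nothing
    return all(e["attributes"].get("prompt") == "<REDACTED>" for e in prompts)


good = [{"name": "user_prompt", "attributes": {"prompt": "<REDACTED>"}}]
leak = [{"name": "user_prompt", "attributes": {"prompt": "example text"}}]
print(prompts_are_redacted(good), prompts_are_redacted(leak))  # True False
```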

## What these files don't cover

- **Server-managed settings**: if your organization also uses [server-managed settings](https://code.claude.com/docs/en/server-managed-settings), have an Owner add the same keys there.
  [How Claude Code combines managed sources](https://code.claude.com/docs/en/managed-settings#how-claude-code-combines-managed-sources) explains which source applies.
  Keep the file on each computer as well, because Cowork (local mode) reads only the managed settings on the computer.
- **Sessions that never read the computer's settings**: the Claude Code GitHub Action, personal accounts on unmanaged computers, and browsers or other apps.
  Your identity provider and network controls have to handle those sessions.
- **Claude Console sign-ins**: `forceLoginOrgUUID` checks claude.ai sign-ins only, so don't give developers Claude Console access.
- **Processes outside the sandbox**: [What runs outside the sandbox](https://code.claude.com/docs/en/sandboxing#what-runs-outside-the-sandbox) lists them, and [Scope](https://code.claude.com/docs/en/sandboxing#scope) shows how to put a boundary around the whole process.
- **Lists that merge across scopes**: `allowedHttpHookUrls`, `sandbox.excludedCommands`, and `sandbox.filesystem.allowWrite` also take entries from a developer's own settings, so treat the managed values as defaults.
  `allowManagedHooksOnly` is what decides which hooks run.
  A developer who widens `allowWrite` to their home directory lets a sandboxed command write shell startup files.
  [Tighten further](#tighten-further) shows how to block those writes.
- **Anything you later allow**: a sandboxed command can send data to any allowlisted host, including other repositories on the same Git host.
  An approved plugin, MCP server, or hook runs outside the sandbox.
- **Injected instructions**: content Claude Code (local mode) reads from repositories, issues, and CI output can direct Claude to move content through the developer's own shell and Git.
  Only the sandbox network allowlist limits where that content goes.
- **Data that outlives the retention period**: cleanup runs only when Claude Code runs, and it never deletes auto memory.
  [Check the retention sweep](https://code.claude.com/docs/en/monitoring-usage#check-the-retention-sweep) shows how to confirm that each computer runs it.
  [Manage local session data](https://code.claude.com/docs/en/hipaa-setup#manage-local-session-data) covers what to delete when a developer leaves.
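
Managed settings can't close the lists that merge across scopes, but you can report what developers add to them.
This is a minimal sketch that takes the parsed contents of one developer settings file; `merged_entries` and the sample values are hypothetical.

```python
MERGING_LISTS = [
    ("allowedHttpHookUrls",),
    ("sandbox", "excludedCommands"),
    ("sandbox", "filesystem", "allowWrite"),
]


def merged_entries(settings):
    """Hypothetical helper: map each non-empty merging list to its entries."""
    report = {}
    for keys in MERGING_LISTS:
        value = settings
        for key in keys:
            # Stop descending once a level is missing or isn't an object.
            value = value.get(key) if isinstance(value, dict) else None
        if value:
            report[".".join(keys)] = value
    return report


# Hypothetical developer file that widens allowWrite to the home directory.
developer = {"sandbox": {"filesystem": {"allowWrite": ["~/"]}}}
print(merged_entries(developer))  # {'sandbox.filesystem.allowWrite': ['~/']}
```

A report like this only detects entries; it doesn't stop them from taking effect.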

## Full documentation

- [Set up Claude Code (local mode) for a HIPAA-ready organization](https://code.claude.com/docs/en/hipaa-setup)
- [Set up Cowork (local mode) for a HIPAA-ready organization](https://claude.com/docs/cowork/hipaa-setup)
- [Managed settings](https://code.claude.com/docs/en/managed-settings) and the [settings reference](https://code.claude.com/docs/en/settings-reference)
- [Sandboxing](https://code.claude.com/docs/en/sandboxing) and [Managed MCP](https://code.claude.com/docs/en/managed-mcp)
