# Settings Examples

Example Claude Code settings files, primarily intended for organization-wide deployments. Use these as starting points and adjust them to fit your needs.

These files may be applied at any level of the [settings hierarchy](https://code.claude.com/docs/en/settings#settings-files), though certain properties take effect only when specified in enterprise (managed) settings (e.g. `strictKnownMarketplaces`, `allowManagedHooksOnly`, `allowManagedPermissionRulesOnly`).
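
One way to catch a misplaced property is to scan a file for these keys before copying it into user or project settings. This minimal sketch assumes the three properties sit at the top level of the JSON object; the helper name `ineffective_keys` is hypothetical and the key list is not exhaustive.

```python
import json

# Assumption: these keys are top-level. The set is illustrative, not exhaustive.
MANAGED_ONLY_KEYS = {
    "strictKnownMarketplaces",
    "allowManagedHooksOnly",
    "allowManagedPermissionRulesOnly",
}


def ineffective_keys(settings_text: str, is_managed: bool) -> list[str]:
    """Hypothetical helper: list managed-only keys found in a non-managed file."""
    settings = json.loads(settings_text)
    if is_managed:
        return []  # Managed settings are where these keys belong.
    return sorted(MANAGED_ONLY_KEYS.intersection(settings))


project_settings = '{"allowManagedHooksOnly": true, "permissions": {}}'
print(ineffective_keys(project_settings, is_managed=False))  # ['allowManagedHooksOnly']
```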


## Configuration Examples

> [!WARNING]
> These examples are community-maintained snippets that may be unsupported or incorrect. You are responsible for the correctness of your own settings configuration.

| Setting | [`settings-lax.json`](./settings-lax.json) | [`settings-strict.json`](./settings-strict.json) | [`settings-bash-sandbox.json`](./settings-bash-sandbox.json) |
|---------|:---:|:---:|:---:|
| Disable `--dangerously-skip-permissions` | ✅ | ✅ | |
| Block plugin marketplaces | ✅ | ✅ | |
| Block user- and project-defined `allow` / `ask` / `deny` permission rules | | ✅ | ✅ |
| Block user- and project-defined hooks | | ✅ | |
| Deny web fetch and search tools | | ✅ | |
| Bash tool requires approval | | ✅ | |
| Bash tool must run inside the sandbox | | | ✅ |
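
To see which rows of this table your own configuration covers, you can check each one against the parsed JSON. This is a rough sketch: the helper `audit` is hypothetical, and the mapping from rows to keys and values (`permissions.disableBypassPermissionsMode`, `permissions.ask`, `permissions.deny`, `sandbox.enabled`, `sandbox.allowUnsandboxedCommands`, and an empty `strictKnownMarketplaces` list) is an assumption to verify against the example files and the settings documentation.

```python
def audit(settings: dict) -> dict[str, bool]:
    """Hypothetical helper: report which table rows a parsed settings file covers."""
    perms = settings.get("permissions", {})
    sandbox = settings.get("sandbox", {})
    # Assumption: each row corresponds to the key and value tested here.
    return {
        "disable_skip_permissions": perms.get("disableBypassPermissionsMode") == "disable",
        "block_marketplaces": settings.get("strictKnownMarketplaces") == [],
        "block_permission_rules": settings.get("allowManagedPermissionRulesOnly") is True,
        "block_hooks": settings.get("allowManagedHooksOnly") is True,
        "deny_web_tools": {"WebFetch", "WebSearch"} <= set(perms.get("deny", [])),
        "bash_requires_approval": "Bash" in perms.get("ask", []),
        "bash_sandboxed": sandbox.get("enabled") is True
        and sandbox.get("allowUnsandboxedCommands") is False,
    }


# Illustrative input aimed at the first two rows only.
example = {
    "permissions": {"disableBypassPermissionsMode": "disable"},
    "strictKnownMarketplaces": [],
}
covered = [row for row, ok in audit(example).items() if ok]
print(covered)  # ['disable_skip_permissions', 'block_marketplaces']
```

This inspects a single file's contents only; it does not account for rules contributed by other levels of the hierarchy.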

## Tips

- Consider merging snippets from the examples above to reach your desired configuration
- Settings files must be valid JSON
- Before deploying configuration files to your organization, test them locally by applying them to `managed-settings.json`, `settings.json`, or `settings.local.json`
- The `sandbox` property applies only to the `Bash` tool; it does not apply to other tools (such as Read, Write, WebSearch, WebFetch, or MCP tools), hooks, or internal commands
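
The merging and JSON-validity tips can be combined in a small script. This minimal sketch parses each snippet (failing on invalid JSON) and deep-merges the results. The helpers `merge` and `combine`, the sample keys under `permissions` and `sandbox`, and the merge rules are assumptions for illustration; they do not describe how Claude Code itself combines levels of the settings hierarchy.

```python
import json


def merge(base, extra):
    """Hypothetical helper. Assumed rules: recurse into objects, union lists, else later wins."""
    if isinstance(base, dict) and isinstance(extra, dict):
        result = dict(base)
        for key, value in extra.items():
            result[key] = merge(base[key], value) if key in base else value
        return result
    if isinstance(base, list) and isinstance(extra, list):
        # Keep order and skip entries already present in base.
        return base + [item for item in extra if item not in base]
    return extra


def combine(*snippets: str) -> dict:
    """Hypothetical helper: parse and merge snippets from left to right."""
    merged = {}
    for text in snippets:
        # json.loads raises JSONDecodeError on comments or trailing commas.
        merged = merge(merged, json.loads(text))
    return merged


# Assumed key names, used only as sample input.
first = '{"permissions": {"deny": ["WebFetch"]}}'
second = '{"permissions": {"deny": ["WebFetch", "WebSearch"]}, "sandbox": {"enabled": true}}'
combined = combine(first, second)
print(json.dumps(combined, indent=2))
```

Taking the union of lists suits deny rules, but it would widen an allowlist, so review the merged output before testing it locally.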

## Deploying via MDM

To distribute these settings as enterprise-managed policy through Jamf, Iru (Kandji), Intune, or Group Policy, see the deployment templates in [`../mdm`](../mdm).

## HIPAA deployments

For an organization that has the HIPAA configuration applied, [`settings-hipaa.json`](./settings-hipaa.json) and [`managed-mcp-hipaa.json`](./managed-mcp-hipaa.json) form a more complete `managed-settings.json` and `managed-mcp.json` pair with sandboxing, a network allowlist, credential protections, and local data retention. [`README-hipaa.md`](./README-hipaa.md) explains each choice and what to edit before deploying.

## Full Documentation

See https://code.claude.com/docs/en/settings for complete documentation on all available managed settings.
